# Connect Claude Desktop to Claude for Government
Source: https://claude.com/docs/government/deploy-desktop/configure

Connect Claude Desktop to Claude for Government: the bootstrap URL, device profiles for macOS, Windows, and Linux, network hosts, updates, and troubleshooting.

> **Who this is for:** IT administrators who install Claude Desktop on agency devices and connect it to Claude for Government.

A fresh install of Claude Desktop connects to claude.ai. To connect it to Claude for Government instead, give each device a setting that tells the app where to reach Claude for Government. On managed devices, the configuration profile also hides the claude.ai sign-in option. Once the setting is in place, everything else that governs the app (which products and features are available, model access, [connectors](/docs/government/connectors/overview), usage limits, a banner message) is controlled through the [tenant](/docs/government/tenant-admin/configuration) and [organization](/docs/government/org-admin/configuration) configuration pages in this portal and delivered to each user when they sign in.

## Choose how to deploy

* **[Configure a single machine](#configure-a-single-machine)** to confirm the app works on a representative device before a wider rollout, or to set up a small group of devices. An administrator installs the app on each device and enters the [bootstrap address](#the-bootstrap-address) in the app's built-in configuration window. On a device set up this way, the user can still sign in to claude.ai.
* **[Deploy to your fleet](#deploy-to-your-fleet)** for a production rollout. Your device management system (for example Intune, Configuration Manager, or Jamf) installs the app with elevated rights and pushes the address as a configuration profile, so end users need no administrator rights to install it.

## Before you begin

* **User accounts exist.** Claude Desktop signs users in to the same accounts as this portal. For each user, including your own test account, check with your tenant administrators that the user can sign in (a [routing rule](/docs/government/tenant-admin/identity-and-access) covers them) and has a [seat tier](/docs/government/org-admin/seat-tiers) with at least one model enabled.
* **Devices and browsers can reach the hosts they need.** Allow the hosts under [Network access](#network-access).
* **The device meets Claude Desktop's requirements.** See the Claude Desktop [system requirements](/docs/third-party/claude-desktop/installation#system-requirements) for macOS and Windows device requirements. For a Windows fleet, work through the [Windows fleet checklist](/docs/government/deploy-desktop/windows-checklist).
* **Devices used for Code have the software your users' work needs.** Code runs its commands with the software installed on the device. Cowork and Advanced file analysis in Chat run theirs in the app's own virtual machine, which includes Python. For Git on Windows, see [Installer and packaging](/docs/government/deploy-desktop/windows-checklist#installer-and-packaging).
* **You have the installer.** The [macOS deployment guide](https://support.claude.com/en/articles/12611117-deploy-claude-desktop-for-macos) and the [Windows deployment guide](https://support.claude.com/en/articles/12622703-deploy-claude-desktop-for-windows) cover where to download the installer and how to distribute it.
* **The app is current.** Deploy Claude Desktop 3.1623.4 or later.
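
When you check installed versions against that minimum, compare each dotted part as a number, because a text comparison sorts `18.35363.0` below `3.1623.4`. This is a minimal sketch, assuming you can export device names and versions from your management system; the function names and the inventory are hypothetical.

```python
MINIMUM = "3.1623.4"  # minimum version stated on this page


def parse_version(text: str) -> tuple:
    """Split a dotted version into integers so it compares numerically."""
    return tuple(int(part) for part in text.split("."))


def outdated(inventory: dict) -> list:
    """Return the names of devices whose version is below the minimum."""
    floor = parse_version(MINIMUM)
    return sorted(
        name for name, version in inventory.items() if parse_version(version) < floor
    )


# Hypothetical inventory: device name -> installed version.
devices = {"laptop-a": "18.35363.0", "laptop-b": "1.34493.0", "laptop-c": "3.1623.4"}
print(outdated(devices))  # ['laptop-b']
```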

### Network access

Connections to the Claude for Government host and its sign-in service use HTTPS on port 443. Claude for Government does not publish IP addresses for its host or its sign-in service, so allowlist both by hostname.

If Anthropic provided your agency with a custom host, also allow the app and the browser to reach the standard Claude for Government host, which your Anthropic representative can name.

* **App traffic.** Allow Claude Desktop on every device to reach the Claude for Government host, which carries the app's configuration and model inference.
* **Browser sign-in traffic.** Allow the browser on every device to reach the Claude for Government host, the Claude for Government sign-in service (a separate host that your Anthropic representative provides), and your agency's identity provider. Sign-in happens in each user's default browser, not in the app.
* **`downloads.claude.ai`.** The app downloads two components from this host. One is the agent helper described under [Endpoint security software](/docs/third-party/claude-desktop/installation-troubleshooting#endpoint-security-software), which Chat, Cowork, and Code all need. The other is the Cowork workspace, which Cowork tasks and Advanced file analysis in Chat need. The app downloads each one whenever the device does not already have the version it needs. The [offline installer](/docs/third-party/claude-desktop/offline-installation) includes both.
* **Hosts for icons, previews, and widgets.** For connector icons, the artifact preview frame, and the interactive widgets that some connectors display, the app reaches the hosts listed under Non-essential services in [Required egress paths](/docs/third-party/claude-desktop/telemetry#required-egress-paths), including `www.claudeusercontent.com` and `www.google.com`. If these hosts are blocked, the app still runs, but without icons, previews, and widgets.
* **Update hosts.** On macOS and Windows, while [automatic updates](#automatic-updates) are on, also allow the hosts listed under Auto-updates in [Required egress paths](/docs/third-party/claude-desktop/telemetry#required-egress-paths). If your network blocks an update feed host listed there, allow `releases.claude.com` in its place and have a tenant administrator or organization owner turn on the [**Check for updates on releases.claude.com**](/docs/government/config/settings#check-for-updates-on-releases-claude-com) switch on the Config page.
* **Hosts your tools and connectors use.** Allow the hosts you add to [Allowed network hosts](/docs/government/config/settings#allowed-network-hosts) (such as package registries), the addresses of any connectors you configure on the Config page (including Microsoft 365 if you set up that connector), and your telemetry collector if you set one.
* **Proxies.** The app supports routing its traffic through your network's proxy server, as the [Security and data handling](/docs/government/security/security-and-data-handling#network-egress-required-domains-and-proxies) page describes. If your proxy inspects TLS, validate sign-in, sending a message, and a shell command that Claude runs on a pilot device before rollout. See also [Network proxy](/docs/third-party/claude-desktop/network-proxy) in the Claude Desktop documentation.
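
One way to spot-check the allowlist from a pilot device is to open a TLS connection to each hostname on port 443. This minimal sketch assumes Python is available on the device and that the device connects directly, so it does not test a path through an explicit proxy. The `check_host` helper is hypothetical and is not part of Claude Desktop.

```python
import socket
import ssl
import sys


def check_host(host: str, port: int = 443, timeout: float = 5.0) -> tuple:
    """Return (True, certificate issuer) or (False, error text) for one host."""
    context = ssl.create_default_context()  # verifies the certificate and hostname
    try:
        # Assumption: direct connection, no explicit proxy.
        with socket.create_connection((host, port), timeout=timeout) as raw:
            with context.wrap_socket(raw, server_hostname=host) as tls:
                fields = tls.getpeercert()["issuer"]
                issuer = dict(pair for rdn in fields for pair in rdn)
                return True, issuer.get("organizationName", "unknown issuer")
    except OSError as error:  # DNS failures, resets, timeouts, and TLS errors
        return False, str(error)


if __name__ == "__main__":
    # Pass hostnames as arguments, for example: downloads.claude.ai
    for name in sys.argv[1:]:
        reachable, detail = check_host(name)
        print(f"{'OK' if reachable else 'FAIL'}\t{name}\t{detail}")
```

An issuer that names your agency or your proxy vendor suggests that the connection is being TLS-inspected. A passing result does not replace validating sign-in and sending a message in the app.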

## The bootstrap address

The setting that holds the address is called `bootstrapUrl`, and its value is the Claude for Government host followed by the fixed path `/gateway-api/user/bootstrap`.

```text
https://<claude-for-government-host>/gateway-api/user/bootstrap
```

The Claude for Government host is the same domain name you use to access Claude for Government. If you are unsure of it, ask your Anthropic representative. The app uses the address exactly as entered, so include the full path.

Use the host exactly as it was provided to your agency. An alias that your agency sets up on its own, such as a DNS record, redirect, or reverse proxy under your own domain that forwards to Claude for Government, does not work as the bootstrap address. The app accepts sign-in addresses only on the host in `bootstrapUrl`, and Claude for Government answers sign-in only on the host provided to your agency, so the app cannot sign in through such an alias.
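
These rules can be checked before the address goes into a profile. The following is a minimal sketch, not the app's own validation; the function names and the `.example` hosts are hypothetical stand-ins.

```python
from urllib.parse import urlsplit

BOOTSTRAP_PATH = "/gateway-api/user/bootstrap"


def bootstrap_url(host: str) -> str:
    """Build the bootstrapUrl value from the host provided to your agency."""
    return f"https://{host}{BOOTSTRAP_PATH}"


def find_problems(url: str, provided_host: str) -> list:
    """List ways that url differs from the expected bootstrap address."""
    parts = urlsplit(url)
    problems = []
    if parts.scheme != "https":
        problems.append("scheme is not https")
    if parts.hostname != provided_host.lower():  # hostname is already lowercased
        problems.append("host is not the provided host (an alias does not work)")
    if parts.path != BOOTSTRAP_PATH:
        problems.append("path is missing or not the fixed bootstrap path")
    return problems


host = "gov-host.example"  # hypothetical host; use the one provided to your agency
print(find_problems(bootstrap_url(host), host))  # []
print(find_problems("https://claude.agency.example", host))  # alias, no path
```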

### How the app uses the bootstrap address

The address is the same for every device and user in your agency and carries no credentials or user information, so the same profile is safe to push to your whole fleet. A request to the address without a signed-in session is refused.
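
Because an unauthenticated request is refused, requesting the address from a device can help separate a refusal from a network failure. The hypothetical `probe` helper reports whatever it receives.

```python
import sys
import urllib.error
import urllib.request


def probe(url: str, timeout: float = 10.0) -> tuple:
    """Return (HTTP status, detail), or (None, error) if no HTTP response arrived."""
    try:
        with urllib.request.urlopen(url, timeout=timeout) as response:
            # Redirects are followed, so report the final address.
            return response.status, response.geturl()
    except urllib.error.HTTPError as error:
        # An HTTP error response arrived, so report its status.
        return error.code, str(error.reason)
    except OSError as error:  # DNS, TLS, timeout, or connection failure
        return None, str(error)


if __name__ == "__main__":
    for address in sys.argv[1:]:  # pass the full bootstrap address
        print(address, probe(address))
```

A status of `None` points at the network path. A web filter's block page also returns an HTTP status, so a status alone does not prove that the request reached Claude for Government.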

When a user chooses **Sign in with your organization**, the app asks the Claude for Government host to start a sign-in, shows the pairing code it receives, and opens the host's sign-in page in the user's default browser. That page asks for the user's agency email address, then sends the browser to the sign-in service and on to your agency's identity provider. After signing in, the user acknowledges the system-use notification, confirms that the code shown in the browser matches the one in the app, and approves.

Claude for Government then issues the app a session for that user, which the app stores encrypted on the device.

The configuration that the app downloads for a user includes [product availability](/docs/government/config/settings#product-availability), [tools, connectors, and plugins](/docs/government/config/settings#integrations), [network and folder limits](/docs/government/config/settings#sessions-and-access), [a banner message](/docs/government/config/settings#appearance), and [telemetry, update, and restart settings](/docs/government/config/settings#compliance-and-telemetry), all of which you manage in this portal. The models the user can choose come from the user's [seat tier](/docs/government/org-admin/seat-tiers).

## Configure a single machine

Video: Pilot Claude Desktop on one machine (1 min 48 s). Narrated with an AI-generated voice, with on-screen captions.

[Transcript](/docs/government/video-walkthroughs#pilot-claude-desktop-on-one-machine)

Claude Desktop has a built-in configuration window that is hidden until you enable developer mode. These steps use it to set the address on one machine.

**1. Launch the app without signing in**

Install Claude Desktop on the test machine and open it. On Windows, the installer registers a Windows system service, so it must run as a local administrator. The claude.ai sign-in screen appears; this is expected before the app is configured. Stay on this screen.

**2. Enable developer mode**

From the **Help** menu, choose **Troubleshooting**, then **Enable Developer Mode**, and confirm the prompt. On Windows the **Help** menu is under the application menu (☰) on the sign-in screen. The app relaunches with a **Developer** menu added.

**3. Open the configuration window**

From the **Developer** menu, choose **Configure Third-Party Inference**. This is the correct option for Claude for Government despite the name.

**4. Enter the bootstrap address**

In the window's left sidebar, click **Source**, which on an unconfigured machine appears last in the list and is dimmed but is still clickable. Enter the full address from [The bootstrap address](#the-bootstrap-address) in the **Bootstrap config URL** field. You do not need to change any other field, because Claude for Government supplies the provider, credentials, and model list after sign-in.

A **Trust bootstrap-delivered settings** switch (the `trustBootstrapDelivery` key) appears once the field has a value. Leave it off. With the switch on, the app trusts everything your Claude for Government host delivers without asking, including connectors and helper scripts that run on the device. That is the same trust the app extends when the bootstrap address comes from machine-wide device management. If you do turn it on, first confirm that the bootstrap address is on your Claude for Government host.

**5. Apply and sign in**

Click **Apply Changes**, then click **Save & Restart** and let the app relaunch. The sign-in screen now offers **Sign in with your organization** alongside the claude.ai option. Choose it. The app shows a pairing code and opens the sign-in page in your browser. Sign in with your agency credentials, confirm that the code in the browser matches the one in the app, and approve.

**6. Confirm the account**

Switch back to Claude. The app shows **Continue as** and the email address that signed in. Check that the address is yours, then click **Continue**.

**7. Allow the gateway address**

After sign-in, the app opens a small **Apply settings from your organization?** window that lists a **Gateway base URL**, the address that Claude for Government tells the app to use for model inference. Expand **Gateway base URL**, confirm that the address is on your Claude for Government host, and then click **Allow**. The app applies none of your organization's settings until you click **Allow**.

If the address is not on your host, do not click **Allow**. Reopen the configuration window from the **Developer** menu, correct the **Bootstrap config URL** in its **Source** section, click **Apply Changes**, and then click **Save & Restart** so that the app relaunches with the corrected address. If the app has no **Developer** menu, repeat the **Enable developer mode** step.

Choosing **Quit**, pressing Esc, or closing the **Apply settings from your organization?** window quits the app, which asks again the next time it opens. For why the app asks and which other settings this prompt can cover, see [Keys that require user consent](/docs/third-party/claude-desktop/bootstrap#keys-that-require-user-consent).

**8. Run the verification checklist**

Work through [Confirm it worked](#confirm-it-worked).

After the test, the same configuration window has an **Export** menu that produces files for your management system, listed under [Export the profile](/docs/third-party/claude-desktop/mdm#2-export-the-profile). If the app has no **Developer** menu, repeat the **Enable developer mode** step. Before exporting, make sure **Trust bootstrap-delivered settings** in the **Source** section is off so the exported files do not carry it. Before you deploy a profile made from these files, make sure it sets the keys listed under [Deploy to your fleet](#deploy-to-your-fleet).

## Deploy to your fleet

Video: Deploy to your fleet (1 min 26 s). Narrated with an AI-generated voice, with on-screen captions.

[Transcript](/docs/government/video-walkthroughs#deploy-to-your-fleet)

Push both the app installer and the configuration profile through your device management system.

The profile needs these keys. In the macOS and Windows profiles, write every value as a string, including `true`. The Linux file uses native JSON types.

| Key | Value | Purpose |
| - | - | - |
| `bootstrapUrl` | `https://<claude-for-government-host>/gateway-api/user/bootstrap` | Required. Points the app at Claude for Government. |
| `disableDeploymentModeChooser` | `true` | Required. Hides the claude.ai sign-in option. Claude for Government also sends this setting, but the profile must set it too (see [`disableDeploymentModeChooser`](/docs/third-party/claude-desktop/configuration#disabledeploymentmodechooser) in the Claude Desktop configuration reference). |
| `deploymentMode` | `3p` | Required on Claude Desktop 4.16336.0 or later. Keeps the app on Claude for Government. Earlier versions read `disableDeploymentModeChooser`, so set both. |

No other keys are needed to connect the app; Claude for Government [supplies everything else](/docs/third-party/claude-desktop/bootstrap) per user after sign-in. If your agency distributes Claude Desktop updates itself, [Automatic updates](#automatic-updates) describes one more key to add.

Once the app loads a user's configuration from Claude for Government, it [ignores the profile's value](/docs/third-party/claude-desktop/configuration-format#which-configuration-source-applies-on-a-device) for most other keys, even a key that has no matching setting on the Config page. Add a key only if the Claude for Government documentation tells you to or the [configuration reference](/docs/third-party/claude-desktop/configuration) labels it **MDM only**.

Leave these keys unset:

* Keys for a separate sign-in provider, such as **`bootstrapOidc`** and **`inferenceGatewayOidc`**. They do not work with Claude for Government, because you cannot connect the app directly to your identity provider.
* **`deploymentDisplayName`** and **`deploymentDisplaySubtitle`**, which name the connection in the app's window. The app discards them once it downloads the user's configuration after sign-in.
* Keys that turn Chat, Cowork, Code, or Advanced file analysis on or off, such as **`desktopHome`**, **`coworkTabEnabled`**, and **`chatAdvancedFileAnalysisEnabled`**. The app follows [Product availability](/docs/government/config/settings#product-availability) on the Config page instead.
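
The required and unset keys can be expressed as a quick check for a macOS or Windows profile, where every value is a string. This is a minimal sketch, assuming you have already loaded the profile's keys into a dictionary. It covers only the keys named on this page, and `lint_profile` and the host are hypothetical.

```python
REQUIRED = {"disableDeploymentModeChooser": "true", "deploymentMode": "3p"}

# Only the keys named on this page; the list is not exhaustive.
LEAVE_UNSET = {
    "bootstrapOidc",
    "inferenceGatewayOidc",
    "deploymentDisplayName",
    "deploymentDisplaySubtitle",
    "desktopHome",
    "coworkTabEnabled",
    "chatAdvancedFileAnalysisEnabled",
}


def lint_profile(profile: dict) -> list:
    """List problems in a macOS or Windows profile's key/value pairs."""
    problems = []
    if not str(profile.get("bootstrapUrl", "")).endswith("/gateway-api/user/bootstrap"):
        problems.append("bootstrapUrl: missing or not the full address")
    for key, expected in REQUIRED.items():
        if profile.get(key) != expected:  # a boolean True is not the string "true"
            problems.append(f"{key}: expected the string {expected!r}")
    for key in sorted(LEAVE_UNSET.intersection(profile)):
        problems.append(f"{key}: leave unset")
    return problems


draft = {
    "bootstrapUrl": "https://gov-host.example/gateway-api/user/bootstrap",  # hypothetical host
    "disableDeploymentModeChooser": True,
    "deploymentMode": "3p",
    "desktopHome": "standard",
}
for problem in lint_profile(draft):
    print(problem)
```

The draft above is flagged twice: once for the boolean value and once for `desktopHome`.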

### macOS

Claude Desktop reads managed preferences in the `com.anthropic.claudefordesktop` domain. Deploy a configuration profile that sets the keys in that domain. Have your management system install the profile for the whole computer, as a [machine profile](/docs/third-party/claude-desktop/mdm#4-deploy-the-configuration), not for one user account, and keep every key in that one profile.

```xml
<key>bootstrapUrl</key>
<!-- substitute the Claude for Government host -->
<string>https://<claude-for-government-host>/gateway-api/user/bootstrap</string>
<key>disableDeploymentModeChooser</key>
<string>true</string>
<key>deploymentMode</key>
<string>3p</string>
```

For a `.mobileconfig` to start from, use the **Export** menu described under [Configure a single machine](#configure-a-single-machine). Before you upload the file, make sure it sets the keys above, and change `PayloadScope` to `System` if it says `User`.
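
Both checks can be scripted. This minimal sketch assumes the exported file is an unsigned property list with `PayloadScope` at the top level. Because the payload layout of the export is not described here, it looks for the key names at any depth. The function names are hypothetical.

```python
import plistlib
import sys
from pathlib import Path

REQUIRED_KEYS = {"bootstrapUrl", "disableDeploymentModeChooser", "deploymentMode"}


def all_keys(node) -> set:
    """Collect every dictionary key at any depth of a parsed property list."""
    if isinstance(node, dict):
        return set(node).union(*(all_keys(value) for value in node.values()))
    if isinstance(node, list):
        return set().union(*(all_keys(item) for item in node))
    return set()


def prepare_profile(data: bytes) -> tuple:
    """Return (profile bytes with User scope changed to System, missing keys)."""
    profile = plistlib.loads(data)  # assumption: the profile is not signed
    if profile.get("PayloadScope") == "User":
        profile["PayloadScope"] = "System"
    missing = sorted(REQUIRED_KEYS - all_keys(profile))
    return plistlib.dumps(profile), missing


if __name__ == "__main__" and len(sys.argv) == 3:
    # Arguments: exported file, output file
    fixed, missing = prepare_profile(Path(sys.argv[1]).read_bytes())
    Path(sys.argv[2]).write_bytes(fixed)
    print("Missing keys:", ", ".join(missing) or "none")
```

The sketch reports missing keys rather than adding them, and it checks key names only, so review the values yourself.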

If you deployed a user-level profile, copy all its keys into the computer-level (machine) profile. On a Mac that has both, do this before the app updates, because newer versions ignore the user-level profile.

### Windows

Claude Desktop reads string (`REG_SZ`) values by name under `HKLM\SOFTWARE\Policies\Claude`. Deliver them with Intune, Group Policy, or any tool that writes machine policy. As a `.reg` file:

```text
Windows Registry Editor Version 5.00

[HKEY_LOCAL_MACHINE\SOFTWARE\Policies\Claude]
; substitute the Claude for Government host
"bootstrapUrl"="https://<claude-for-government-host>/gateway-api/user/bootstrap"
"disableDeploymentModeChooser"="true"
"deploymentMode"="3p"
```

Before you deploy a `.reg` file from the **Export** menu, check that the line in square brackets names `HKEY_LOCAL_MACHINE`, and change it if it does not. Under `HKEY_CURRENT_USER`, the app asks each user to allow the gateway address after sign-in, as in the **Allow the gateway address** step under [Configure a single machine](#configure-a-single-machine).
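
If you package exports often, the hive change can be scripted. This is a minimal sketch, assuming the file is either UTF-16 with a byte order mark or UTF-8, and that only the hive name needs to change; `use_machine_hive` is a hypothetical helper.

```python
import codecs
import sys
from pathlib import Path

USER_HIVE = "[HKEY_CURRENT_USER"
MACHINE_HIVE = "[HKEY_LOCAL_MACHINE"


def use_machine_hive(data: bytes) -> bytes:
    """Rewrite HKEY_CURRENT_USER key lines to HKEY_LOCAL_MACHINE."""
    # Assumption: UTF-16 LE with a BOM, otherwise UTF-8. Both codecs keep the BOM.
    encoding = "utf-16-le" if data.startswith(codecs.BOM_UTF16_LE) else "utf-8"
    lines = []
    for line in data.decode(encoding).splitlines(keepends=True):
        if line.upper().startswith(USER_HIVE + "\\"):
            line = MACHINE_HIVE + line[len(USER_HIVE):]  # keep the rest of the key path
        lines.append(line)
    return "".join(lines).encode(encoding)


if __name__ == "__main__" and len(sys.argv) == 3:
    # Arguments: exported file, output file
    Path(sys.argv[2]).write_bytes(use_machine_hive(Path(sys.argv[1]).read_bytes()))
```

Open the output file afterward and confirm that the bracketed line reads `HKEY_LOCAL_MACHINE\SOFTWARE\Policies\Claude`.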

Keep every value in the same hive as `bootstrapUrl`, because once any value exists under `HKLM\SOFTWARE\Policies\Claude` the app ignores `HKEY_CURRENT_USER` entirely.

Cowork, the agentic workspace in Claude Desktop, requires the **Virtual Machine Platform** Windows optional feature. The [Windows fleet checklist](/docs/government/deploy-desktop/windows-checklist) covers [that feature](/docs/government/deploy-desktop/windows-checklist#cowork-virtualization) and the remaining Windows prerequisites, and explains what to do [if some devices are not ready for Cowork](/docs/government/deploy-desktop/windows-checklist#if-some-devices-are-not-ready-for-cowork).

### Linux

Place a JSON file at `/etc/claude-desktop/managed-settings.json` containing these keys at the top level.

```json
{
  "bootstrapUrl": "https://<claude-for-government-host>/gateway-api/user/bootstrap",
  "disableDeploymentModeChooser": true
}
```

Once the device runs Claude Desktop 4.16336.0 or later, add `"deploymentMode": "3p"`. Earlier versions treat a key they don't recognize in this file as an error.
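
For a fleet with mixed versions, you can generate the file per device so that older installs never receive the newer key. This minimal sketch assumes your tooling already knows each device's installed version; `managed_settings` and the host are hypothetical.

```python
import json


def managed_settings(host: str, version: str) -> str:
    """Return the contents of managed-settings.json for one device."""
    settings = {
        "bootstrapUrl": f"https://{host}/gateway-api/user/bootstrap",
        "disableDeploymentModeChooser": True,  # native JSON boolean on Linux
    }
    # Earlier versions treat this key as an error, so add it only from 4.16336.0.
    if tuple(int(part) for part in version.split(".")) >= (4, 16336, 0):
        settings["deploymentMode"] = "3p"
    return json.dumps(settings, indent=2) + "\n"


print(managed_settings("gov-host.example", "4.16336.0"))  # hypothetical host
```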

The file must be a regular file (not a symlink), and the file and its directory must be owned by root and must not be group- or world-writable. [The Linux configuration file](/docs/third-party/claude-desktop/configuration-format#the-linux-configuration-file) in the Claude Desktop documentation describes what the app does when the permissions are wrong.
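
These ownership and permission rules can be checked on a device before launching the app. The following is a minimal sketch of the rules as stated here, not the app's own check; `permission_problems` is a hypothetical helper.

```python
import stat
from pathlib import Path

SETTINGS = Path("/etc/claude-desktop/managed-settings.json")


def permission_problems(path: Path) -> list:
    """List violations of the file type, ownership, and write-permission rules."""
    try:
        file_info = path.lstat()  # lstat does not follow a symlink
    except FileNotFoundError:
        return [f"{path}: missing"]
    problems = []
    if not stat.S_ISREG(file_info.st_mode):
        problems.append(f"{path}: not a regular file")
    # The same two rules apply to the file and to its directory.
    for item, info in ((path, file_info), (path.parent, path.parent.stat())):
        if info.st_uid != 0:
            problems.append(f"{item}: not owned by root")
        if info.st_mode & (stat.S_IWGRP | stat.S_IWOTH):
            problems.append(f"{item}: group- or world-writable")
    return problems


if __name__ == "__main__":
    print("\n".join(permission_problems(SETTINGS)) or "OK")
```

For example, a root-owned file with mode `644` in a root-owned directory with mode `755` meets these rules.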

### Order of deployment

Deploy the configuration before the app wherever you can. A user whose device already has the profile opens Claude Desktop for the first time and lands directly on the Claude for Government sign-in screen, with no opportunity to sign in to claude.ai by mistake. The app reads managed configuration at launch. After you change the profile on a device where the app is already running, have the user fully quit it, including from the menu bar or system tray, and reopen it.

Once the profile sets `bootstrapUrl`, `disableDeploymentModeChooser`, or any other key except [the few that Claude Desktop exempts](/docs/third-party/claude-desktop/mdm#update-keys-and-managed-precedence), the device is managed. The in-app configuration window becomes read-only, and the app ignores any configuration saved in that window.

Turning on developer mode does not change this: the configuration window stays read-only, so users can view the connection there but not change it. If a group of users needs a different connection, scope a different profile to their devices in your management system, or leave those devices without a profile and set them up as described under [Configure a single machine](#configure-a-single-machine). Removing the profile returns the device to local control.

### Automatic updates

On macOS and Windows, Claude Desktop downloads and installs its own updates by default. If your agency distributes Claude Desktop updates itself, turn automatic updates off in both of the following places so that devices stop updating themselves.

* **On the Config page.** Have a tenant administrator turn on [Block automatic updates](/docs/government/config/settings#block-automatic-updates) and [lock](/docs/government/config/overview#locks) it, so that no level below theirs can turn updates back on. An organization owner can turn it on for their own organization but can't lock it.
* **In the profile.** Add `disableAutoUpdates` with the value `true` beside [`bootstrapUrl`](#the-bootstrap-address) in the [macOS](#macos) or [Windows](#windows) profile of each device that should stop updating. The app then follows the Config page setting whenever it starts with a user signed in and can reach Claude for Government. It follows this key at other starts, such as after a user signs out.

A change takes effect after the app restarts. To turn automatic updates back on, undo both. If you leave automatic updates on, see [Restart deadline for updates](/docs/government/config/settings#restart-deadline-for-updates).

Where automatic updates stay on, Claude Desktop 18.35363.0 or later doesn't check for updates on a device with your profile until the user has signed in to Claude for Government. To update a device before that, deploy the new version yourself.

On Claude Desktop versions earlier than 1.25927.0, the Config page setting alone does not reliably stop updates. On those versions, the app follows the profile's key at every start, so automatic updates stay off for signed-in users too, until you remove the key.
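
The reason to set both can be sketched as a small decision function. It is a simplified reading of this section, not the app's logic. It assumes that an unset key behaves like `false`, treats the unreliable Config page setting on older versions as having no effect, and leaves out the first-sign-in behavior of 18.35363.0 or later. All names are hypothetical.

```python
def updates_blocked(
    version: tuple,
    signed_in_and_reachable: bool,
    config_page_blocks: bool,
    profile_key_blocks: bool,  # assumption: False when disableAutoUpdates is unset
) -> bool:
    """Say whether automatic updates are off for one start of the app."""
    if version < (1, 25927, 0):
        return profile_key_blocks  # older versions follow the key at every start
    if signed_in_and_reachable:
        return config_page_blocks  # the Config page setting applies
    return profile_key_blocks  # other starts, such as after sign-out


current = (4, 16336, 0)
print(updates_blocked(current, True, False, True))   # False: key only, signed in
print(updates_blocked(current, False, True, False))  # False: setting only, signed out
print(updates_blocked(current, True, True, True))    # True: both set
print(updates_blocked(current, False, True, True))   # True: both set
```

Either control alone leaves some starts uncovered, while the two together cover every case in the sketch.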

#### If a Mac asks for an administrator's credentials

On a Mac, macOS can ask a user who is not an administrator for an administrator's credentials before an update installs, with the message **An update is ready to install. Claude is trying to add a new helper tool.** The user can click **Cancel** and keep working, and is asked again later. Claude Desktop 18.57950.0 or later can first show **Claude needs an administrator to update** or **Update with admin password**, and macOS asks after the user starts the update from there.

* **On a Mac that one person uses.** To stop the message, deploy the `.pkg` of Claude Desktop 7.37095.0 or later, following [Update Claude Desktop on Macs with standard user accounts](/docs/third-party/claude-desktop/updates#update-claude-desktop-on-macs-with-standard-user-accounts). Updates then install without the message once the user has signed in to Claude for Government. If the message comes back, deploy the `.pkg` again the same way.
* **On a Mac that several people use.** The `.pkg` [doesn't stop the message for everyone](/docs/third-party/claude-desktop/updates#update-claude-desktop-on-macs-with-standard-user-accounts). Instead, add `disableAutoUpdates` to the Mac's profile, and have a tenant administrator turn on and lock **Block automatic updates** for a [directory group](/docs/government/config/overview#group-specific-settings) that includes those people. Before choosing the group, see [When someone belongs to more than one group](/docs/government/config/overview#when-someone-belongs-to-more-than-one-group). Then deploy each new version yourself, to every Mac and Windows computer that the group's members use.

#### Updates on Linux

On Linux, the app does not download or install its own updates. With the standard installer, apt installs them, and with the [offline installer](/docs/third-party/claude-desktop/offline-installation#update-the-offline-package-on-linux), you deliver each new version. The **Block automatic updates** setting and the `disableAutoUpdates` key do not affect either method. To stop the app from checking Anthropic's [update hosts](/docs/third-party/claude-desktop/telemetry#required-egress-paths) for a new version, turn on the setting and add the key to the [Linux file](#linux). To keep Linux devices on the versions your agency distributes, follow [Auto-updates](/docs/third-party/claude-desktop/telemetry#auto-updates) in the Claude Desktop documentation.

## Confirm it worked

Video: Verify a managed device and spot common failures (1 min 35 s). Narrated with an AI-generated voice, with on-screen captions.

[Transcript](/docs/government/video-walkthroughs#verify-a-managed-device-and-spot-common-failures)

Run through these checks on a configured machine from either path.

**1. Check the sign-in screen**

Launch the app. The sign-in screen offers **Sign in with your organization**. If the profile sets `disableDeploymentModeChooser` to `true`, the claude.ai sign-in option is hidden. If only the claude.ai sign-in appears, the configuration did not reach the app.

**2. Check that the device is managed**

On a device that received the profile through your management system, open the configuration window (the second and third steps of the single-machine path). It should be read-only with a banner noting that your organization manages the configuration. If it is still editable, no recognized key reached the app, even if your management console reports the profile as delivered. The diagnostic report (next step) shows what the app read.

**3. Generate a diagnostic report**

From **Help**, choose **Troubleshooting**, then **Generate Diagnostic Report**, and click **Export to file**. In the saved `.zip` file, `managed-config.txt` shows where the configuration was read from and each key's configured or default value, and lists anything it could not parse under `Parse errors`. Secret values are redacted. If the report has no such file, no configuration reached the app.

**4. Sign in and send a message**

Sign in as a provisioned test user. If the app asks **Apply settings from your organization?**, answer it as in the **Allow the gateway address** step under [Configure a single machine](#configure-a-single-machine). Then send a message. Confirm that Claude replies and that the model picker lists the models you expect for that user's seat tier.

**5. Confirm per-user settings arrived**

After sign-in, what the app offers matches that user's [product availability](/docs/government/config/settings#product-availability) settings, and any organization-managed connectors appear in the app. One end-to-end test is to set a short [banner message](/docs/government/config/settings#appearance) on the tenant [Config](/docs/government/tenant-admin/configuration) page during rollout; if the message appears across the top of the app after sign-in, per-user delivery is working. If sign-in succeeds but none of these settings arrive, re-check the configured address.
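
If you collect diagnostic reports (step 3) from several pilot devices, a short script can summarize them. This minimal sketch assumes `managed-config.txt` is UTF-8 text that may sit in any folder of the `.zip`, and that the text from `Parse errors` onward is the part to review. The function names are hypothetical.

```python
import sys
import zipfile
from pathlib import PurePosixPath


def read_managed_config(report):
    """Return the text of managed-config.txt, or None if the report lacks it."""
    with zipfile.ZipFile(report) as archive:
        for name in archive.namelist():
            # Assumption: the file may be nested, so match on its base name.
            if PurePosixPath(name).name == "managed-config.txt":
                return archive.read(name).decode("utf-8", errors="replace")
    return None


def summarize(report) -> str:
    """Describe one report: no configuration, parse errors, or neither."""
    text = read_managed_config(report)
    if text is None:
        return "No managed-config.txt: no configuration reached the app"
    _, marker, rest = text.partition("Parse errors")
    return marker + rest if marker else "No Parse errors section found"


if __name__ == "__main__":
    for path in sys.argv[1:]:  # pass one or more exported .zip files
        print(f"{path}: {summarize(path)}")
```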

## Troubleshooting

| What you see | Likely cause | What to do |
| - | - | - |
| Only the claude.ai sign-in screen; no organization option | The configuration never reached the app: the profile was not delivered, a key name is misspelled, the value is in the wrong location or registry type, or the app was not relaunched after the change. On a Mac, `bootstrapUrl` may not be in the [computer-level profile](#macos). A profile that sets a key such as `desktopHome` or an `otlp*` telemetry key but no `bootstrapUrl` also produces this screen, even on a device that was set up in the app's configuration window | Verify delivery in your management console and check a [diagnostic report](#confirm-it-worked). If the profile has no `bootstrapUrl`, add it or remove the profile. On a Mac with both profiles, copy all your keys into the computer-level one. Then fully quit and reopen the app |
| A message at launch that begins "Ask your IT administrator to put every Claude setting in this Mac's machine profile", or, on Claude Desktop versions earlier than 19.9903.0, a box that begins "Claude's settings on this Mac need attention from your IT administrator" | The Mac has a user-level profile that sets keys the computer-level profile doesn't | Copy those keys into the [computer-level profile](#macos), or remove the user-level profile. Then fully quit and reopen the app |
| Sign-in times out, or the browser says the code expired | The app stops waiting after about five minutes | Start sign-in again; a fresh code is issued |
| Sign-in fails as soon as the user chooses **Sign in with your organization**, and `main.log` says that an address "must be same-origin" as the configured host. The sign-in screen can say **This server isn't set up for sign-in** | `bootstrapUrl` points at an alias that your agency operates, rather than the host provided to your agency (see [The bootstrap address](#the-bootstrap-address)) | Use the host provided to your agency in `bootstrapUrl`, exactly as provided, redeploy the profile, then fully quit and reopen the app |
| The diagnostic report or `main.log` shows "Managed configuration is invalid; local settings are disabled until it is fixed" | The app detected a managed profile but could not read any of its values | Correct the profile and redeploy. The [diagnostic report](#confirm-it-worked) lists what the app could not parse |
| Signed in, but the model picker is empty, or the app shows a **Configuration can't be used** or **Your organization's settings can't be used** banner whose **Details** or **Copy report for IT** text says the provider returned no usable models | The user has no seat tier, or none of the tier's models is available in Claude for Government. Nothing is wrong with the device's configuration | Have an organization owner check the user's seat tier on the [Users](/docs/government/org-admin/users) page and the tier's models on the [Seat tiers](/docs/government/org-admin/seat-tiers) page |
| An **Apply settings from your organization?** window appears after sign-in or at every launch, or the app quits when the user dismisses that window | The bootstrap address was entered in the app or set per user (for example under `HKEY_CURRENT_USER`), and the user has not yet clicked **Allow** | Have the user answer it as in the **Allow the gateway address** step under [Configure a single machine](#configure-a-single-machine). If the address is not on your host, check the bootstrap address configured on that device. To stop the prompt across a fleet, deliver the bootstrap address through machine-wide device management, as described under [Deploy to your fleet](#deploy-to-your-fleet) |
| The browser shows a connection error instead of Claude for Government or its sign-in page: "Secure Connection Failed" with `PR_CONNECT_RESET_ERROR` in Firefox, or `ERR_CONNECTION_RESET` in Chrome | A web filter, firewall, or proxy reset the connection, either on your agency's network or on the Claude for Government side. | If the address opens in another browser on the same computer, check the first browser's proxy and DNS settings. Otherwise, open the address from outside your agency's network, for example on a phone using cellular data. If the phone shows a web page, not a connection error, have your network team allow the host in that address and the hosts described under [Network access](#network-access). If the phone also fails, or the team finds no block, contact your Anthropic representative with the address, the time and time zone of the error, and your network's public IP addresses. |
| During sign-in, the browser shows a Microsoft page titled "You cannot access this right now", sometimes in one browser but not in another | Microsoft Entra ID shows this page when one of your agency's Conditional Access policies blocks the sign-in, for example a policy that limits which browsers, devices, or locations can sign in. The refusal happens before the sign-in reaches Claude for Government, so nothing in the app or in this portal changes it | Ask your identity team to find the failed sign-in in the identity provider's sign-in logs. Then have that team adjust the policy, or have the user sign in from a browser or device the policy allows (Claude Desktop opens sign-in in the computer's default browser) |
| The app shows a **Sign in again** button with a message such as **Your session has expired** or **Couldn't verify your sign-in**, or a device that was already set up opens to the sign-in screen | The user's Claude for Government session ended. A session ends after a period of inactivity that the [**Session idle timeout**](/docs/government/config/settings#session-idle-timeout) setting controls, or when it reaches the [**Maximum session length**](/docs/government/config/settings#maximum-session-length) if one is set. A session also ends when the user or an administrator signs it out. Leaving the app open does not by itself keep a session alive. [How long sessions last](/docs/government/account/sessions#how-long-sessions-last) lists other ways a session ends | Have the user sign in again. If people are asked to sign in more often than you intend, ask a tenant administrator or organization owner to review **Session idle timeout** and **Maximum session length** on the [Config](/docs/government/tenant-admin/configuration) page |
| A **Configuration sync issue** banner appears on a Claude Desktop version earlier than 1.34493.0 | On these versions, an ended session can appear as this banner. Versions earlier than 1.32352.0 that ask for the **Apply settings from your organization?** approval also show the banner, with the message "bootstrap response is missing required field(s): inferenceGatewayBaseUrl" | Update the app to the latest version, then have the user sign in again or answer the approval prompt |
| A notice says "Claude may stop connecting to some older servers", or a window is titled **Some servers may need an update** | The notice is an advance warning about connections to older servers | Follow [Notice about older servers](/docs/third-party/claude-desktop/older-servers) |
| **This version of Claude Desktop is too old for the Code tab** | The app's [agent helper](/docs/third-party/claude-desktop/installation-troubleshooting#endpoint-security-software) is older than the version Claude for Government accepts in Code, because the app is out of date or hasn't downloaded its new helper. Chat and Cowork aren't affected | [Update the app](#before-you-begin), allow [`downloads.claude.ai`](#network-access), then restart the app |
| In Chat, Claude can't open a Word, Excel, or PowerPoint file that the user attached, or can't work with a very large PDF | The app is out of date, [**Advanced file analysis in Chat**](/docs/government/config/settings#advanced-file-analysis-in-chat) isn't in effect for the user, or Claude Desktop can't start Claude's workspace on the device | [Update the app](#before-you-begin). Then have a tenant administrator or organization owner look up the user in [**Compare config across levels**](/docs/government/config/overview#comparing-settings-across-levels) and check that **Claude Desktop home** isn't **Chat only** and that **Advanced file analysis in Chat** and **Shell commands** are on. On Windows, check that the user is running Claude Desktop installed from the [`.msix` package](/docs/government/deploy-desktop/windows-checklist#installer-and-packaging), and that the device has the latest Windows update and meets the [Cowork virtualization](/docs/government/deploy-desktop/windows-checklist#cowork-virtualization) requirements |
| **Couldn't attach**, with "files from this location are limited to 400MB" | The file is larger than 400 MB, and it is in OneDrive or on a drive other than the computer's main one | Have the user copy the file to a folder on the computer's main drive that OneDrive doesn't sync, such as Downloads, and attach it from there |
| [Web search](/docs/government/config/settings#web-search) is on for your organization and chat works, but a user does not have web search: under **Plugins > Connectors** (**Customize > Connectors** on [earlier versions](/docs/government/desktop/plugins#find-and-install-plugins)), **Web Search** shows as not connected and **Connect** fails | A firewall or secure web gateway on that user's network path filters traffic by application. Claude Desktop connects to web search on your Claude for Government host over HTTPS, and such equipment can classify that connection as Model Context Protocol (MCP) traffic and block it even when the host itself is allowed | Ask your network team to allow this traffic to your Claude for Government host for the affected users. The user's `main.log` records each failed attempt, including any block page the network returned. Then have the user select **Connect** next to **Web Search**, or restart the app |
| The app shows **Couldn't download Claude's workspace**, or **Failed to start Claude's workspace** with a download error under it, or a session fails to start with **Couldn't download Claude Code** or **Couldn't install Claude Code** ("Host Claude Code binary not available" in Chat and Cowork before Claude Desktop 6.6395.0) | Claude Desktop could not download a complete, verified copy of the Cowork workspace or the [agent helper](/docs/third-party/claude-desktop/installation-troubleshooting#endpoint-security-software) from `downloads.claude.ai` | Follow [Cowork workspace or Claude CLI fails to download](/docs/third-party/claude-desktop/installation-troubleshooting#workspace-or-claude-cli-fails-to-download) in the Claude Desktop documentation |
| Chat conversations, Cowork tasks, or Code sessions fail to start with **Claude Code crashed**, **Claude Code couldn't start** (in Chat and Cowork from Claude Desktop 5.1231.0), or **Managed settings kept Claude Code from starting**, and `main.log` says that Claude Code "is newer than the maximum version allowed by your organization" | The device's [Claude Code managed settings](/docs/government/deploy-claude-code/configure#deploy-the-settings) set a maximum version below the version of Claude Code in Claude Desktop's [agent helper](/docs/third-party/claude-desktop/installation-troubleshooting#endpoint-security-software), which runs Chat, Cowork, and Code. An app update can bring a newer Claude Code that exceeds that maximum | Raise or remove [`requiredMaximumVersion`](https://code.claude.com/docs/en/settings-reference#requiredmaximumversion) in those settings on the device |
| On a Windows device, the app shows **A Windows security policy is blocking Claude's workspace** | A Group Policy or MDM policy applied to the device assigns the **Log on as a service** right without the `NT VIRTUAL MACHINE\Virtual Machines` group, or lists that group under **Deny log on as a service** | Follow [Windows security policy blocks the Cowork workspace](/docs/third-party/claude-desktop/installation-troubleshooting#windows-security-policy-blocks-the-workspace) in the Claude Desktop documentation |
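
For the connection-reset and download rows in the table, it can help to know how a connection fails before you involve your network team. The following is a minimal sketch that attempts a TLS handshake with each host you name and labels the result. It assumes Python 3 is on the device and that the device connects directly on port 443. The `classify` and `probe` functions, their labels, and the 10-second timeout are hypothetical and are not part of Claude Desktop.

```python
import socket
import ssl
import sys


def classify(error):
    """Hypothetical helper: map a connection error to a short label."""
    if isinstance(error, ConnectionResetError):
        return "reset"        # the connection was reset in transit or by the peer
    if isinstance(error, ConnectionRefusedError):
        return "refused"      # the connection attempt was actively refused
    if isinstance(error, socket.gaierror):
        return "dns"          # the host name did not resolve
    if isinstance(error, (socket.timeout, TimeoutError)):
        return "timeout"      # no answer within the time limit
    if isinstance(error, ssl.SSLCertVerificationError):
        return "certificate"  # the presented certificate was not trusted
    return "other"


def probe(host, port=443, timeout=10.0):
    """Hypothetical helper: try a direct TLS handshake and return a label."""
    # Assumption: a direct connection. System proxy settings are not used.
    context = ssl.create_default_context()
    try:
        with socket.create_connection((host, port), timeout=timeout) as raw:
            with context.wrap_socket(raw, server_hostname=host):
                return "ok"
    except OSError as error:  # socket and ssl errors both derive from OSError
        return classify(error)


if __name__ == "__main__":
    # Pass host names as arguments, for example downloads.claude.ai.
    for name in sys.argv[1:]:
        print(f"{name}: {probe(name)}")
```

Run it with your Claude for Government host and `downloads.claude.ai` as arguments, both inside and outside your agency's network, and compare the labels. An `ok` result shows only that the handshake completed, so it does not rule out filtering by application, such as the web search case.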

For anything else, check the app's log. The app writes it to `~/Library/Logs/Claude-3p/main.log` on macOS, `%LOCALAPPDATA%\Claude-3p\logs\main.log` on Windows, and `~/.config/Claude-3p/logs/main.log` on Linux (`~/.config/Claude/logs/main.log` until the app is configured). The diagnostic report from the verification checklist produces a bundle that you can send to your Anthropic representative. [Review the bundle](/docs/third-party/claude-desktop/installation-troubleshooting#generate-a-diagnostic-report) before you send it.
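
To search the log the same way on every platform, a short script can pick the path and filter for a phrase. This is a minimal sketch, assuming Python 3 is on the device, the script runs as the affected user, and the log is UTF-8 text. The paths and the default phrase come from this page; the `log_candidates` and `matching_lines` names are hypothetical.

```python
import os
import sys
from pathlib import Path


def log_candidates(platform, home, local_app_data=None):
    """Hypothetical helper: list possible main.log paths for a sys.platform value."""
    home = Path(home)
    if platform == "darwin":
        return [home / "Library" / "Logs" / "Claude-3p" / "main.log"]
    if platform == "win32":
        return [Path(local_app_data) / "Claude-3p" / "logs" / "main.log"]
    # Linux: the configured location first, then the one used before configuration.
    return [
        home / ".config" / "Claude-3p" / "logs" / "main.log",
        home / ".config" / "Claude" / "logs" / "main.log",
    ]


def matching_lines(path, phrase):
    """Hypothetical helper: return lines that contain phrase, ignoring case."""
    # Assumption: UTF-8 text. Undecodable bytes are replaced instead of raising.
    with open(path, encoding="utf-8", errors="replace") as log:
        return [line.rstrip("\n") for line in log if phrase.lower() in line.lower()]


if __name__ == "__main__":
    default = "is newer than the maximum version allowed by your organization"
    search = sys.argv[1] if len(sys.argv) > 1 else default
    paths = log_candidates(sys.platform, Path.home(), os.environ.get("LOCALAPPDATA"))
    for candidate in paths:
        if candidate.is_file():  # skip locations the app has not written to
            for match in matching_lines(candidate, search):
                print(f"{candidate}: {match}")
```

Pass a different phrase as the first argument to look for another message. The script only reads the log and prints nothing when there is no match.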

## Things to know

* Configuration changes made in this portal do not need to be pushed to devices. The app re-checks Claude for Government for changes about every 10 minutes (about every 30 minutes on Claude Desktop versions earlier than 1.46388.1) and at each launch. See [When changes take effect](/docs/government/config/overview#when-changes-take-effect).
* The model picker reflects new and retired models without any profile change; model access is controlled through [seat tiers](/docs/government/org-admin/seat-tiers). [Models in Claude Desktop](/docs/government/desktop/models) covers models that need a newer version of Claude Desktop.
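
If your fleet runs mixed versions, you can estimate each device's re-check interval from its app version. This is a minimal sketch, assuming version strings are dot-separated integers like the ones on this page. The 1.46388.1 threshold and the approximate intervals come from the list above; the `parse_version` and `recheck_minutes` names are hypothetical.

```python
def parse_version(text):
    """Hypothetical helper: turn "1.46388.1" into (1, 46388, 1)."""
    # Assumption: every part is an integer, with no suffix such as "-beta".
    return tuple(int(part) for part in text.split("."))


def recheck_minutes(version):
    """Hypothetical helper: approximate minutes between configuration re-checks."""
    # Versions earlier than 1.46388.1 re-check about every 30 minutes.
    if parse_version(version) < parse_version("1.46388.1"):
        return 30
    return 10


print(recheck_minutes("1.34493.0"))  # prints 30
print(recheck_minutes("1.46388.1"))  # prints 10
```

Comparing integer tuples avoids the ordering mistakes of comparing version strings as text, where a shorter part such as `9` sorts after `46388`.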