# Windows fleet checklist
Source: https://claude.com/docs/government/deploy-desktop/windows-checklist

Checks to make on Windows devices, the MSIX installer, application control, and virtualization before you deploy Claude Desktop for Claude for Government.

> **Who this is for:** IT administrators and desktop engineering teams who are preparing a Windows fleet for Claude Desktop connected to Claude for Government.

Use this checklist to confirm what your devices and policies need before you push Claude Desktop to a Windows fleet. Several items concern the virtual machine that Claude Desktop runs on each device for Cowork, the agentic workspace in Claude Desktop, and for Advanced file analysis in Chat. When every item is in place, follow [Connect Claude Desktop to Claude for Government](/docs/government/deploy-desktop/configure) to deliver the managed settings and the app.

## Device requirements

* **Windows version and architecture.** See the Claude Desktop [system requirements](/docs/third-party/claude-desktop/installation#system-requirements). Devices in Windows S mode cannot run Claude Desktop. On Windows 10 and Windows Server 2022, deploy [Claude Desktop 6.28899.6](/docs/cowork/changelog#v6-28899-6) or later, because Cowork can fail to start on those systems with earlier versions of the app.
* **Memory and disk.** Plan for at least 8 GB of memory and about 20 GB of free space on the drive that holds `%LOCALAPPDATA%`. Cowork keeps its workspace there. On a device with less memory, Cowork tasks can run slowly or fail.
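
If you can export hardware inventory from your management system, a short script can flag devices that miss these requirements. The following is a minimal sketch: the `Device` fields, the device names, and the sample app version are hypothetical, and it covers only the thresholds listed here, not the full system requirements.

```python
from dataclasses import dataclass

MIN_MEMORY_GB = 8
MIN_FREE_GB = 20
# Minimum app version for the two older Windows releases below.
MIN_APP_VERSION = (6, 28899, 6)
OLDER_WINDOWS = {"Windows 10", "Windows Server 2022"}


@dataclass
class Device:
    """Hypothetical inventory record; map it to your own export."""
    name: str
    windows: str      # for example "Windows 11"
    s_mode: bool
    memory_gb: float  # installed memory
    free_gb: float    # free space on the drive that holds %LOCALAPPDATA%


def parse_version(text: str) -> tuple:
    """Turn "6.28899.6" into (6, 28899, 6) so versions compare numerically."""
    return tuple(int(part) for part in text.split("."))


def problems(device: Device, app_version: str) -> list:
    """List the requirements the device misses for the planned app version."""
    found = []
    if device.s_mode:
        found.append("S mode")
    if device.windows in OLDER_WINDOWS and parse_version(app_version) < MIN_APP_VERSION:
        found.append("app version too old")
    if device.memory_gb < MIN_MEMORY_GB:
        found.append("low memory")
    if device.free_gb < MIN_FREE_GB:
        found.append("low disk space")
    return found


# Hypothetical device and app version.
print(problems(Device("pc-02", "Windows 10", False, 8, 12), "6.9999.0"))
# ['app version too old', 'low disk space']
```

Compare versions as numbers rather than strings, because `"6.9999.0"` sorts after `"6.28899.6"` as text. Use installed memory rather than usable memory, which Windows usually reports as slightly lower.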

## Installer and packaging

* **Use the `.msix` package.** Cowork and Advanced file analysis in Chat are available only when Claude Desktop is installed from the `.msix` package. When you replace a legacy `.exe` install, deploy a [current version](/docs/government/deploy-desktop/configure#before-you-begin) of the `.msix`. See [Install the app](/docs/third-party/claude-desktop/installation#install-the-app).
* **Install machine-wide.** Have your management system (for example Intune or Configuration Manager) provision the package for all users from the system account, or provision it from an elevated PowerShell session with `Add-AppxProvisionedPackage` or the equivalent DISM command. The package registers a Windows service that Cowork uses, so an install run by a standard user fails, and a manual install requires local administrator rights. The [Windows deployment guide](https://support.claude.com/en/articles/12622703-deploy-claude-desktop-for-windows) covers downloading and distributing the package.
* **Allow trusted app installation.** Make sure Windows policy allows trusted app packages to install from outside the Microsoft Store. If your security baseline configures **Allow all trusted apps to install** (the `ApplicationManagement/AllowAllTrustedApps` policy), set it to enabled. Windows Developer Mode is not required.
* **Intune scripts.** For Intune, Anthropic publishes [install and detection scripts](https://downloads.claude.ai/releases/enterprise/intune/Claude-Intune-README.md) that deploy the `.msix` as a Win32 app, so that Intune keeps reporting the app as installed after the app updates itself.
* **Offline installer.** For networks that cannot reach `downloads.claude.ai`, deploy the [offline installer](/docs/third-party/claude-desktop/offline-installation), which includes the components that the app otherwise downloads from that host, as listed under [Network access](/docs/government/deploy-desktop/configure#network-access). On a device that already has the standard package, follow [Replace the standard package with the offline package on Windows](/docs/third-party/claude-desktop/offline-installation#replace-the-standard-package-with-the-offline-package-on-windows). To keep devices on those networks from updating themselves, see [Automatic updates](/docs/government/deploy-desktop/configure#automatic-updates).
* **Nothing else to pre-install.** The `.msix` package is self-contained, with no separate runtimes or frameworks to install first.
* **Software intake.** The package is MSIX rather than MSI or EXE. If your software intake process names MSI or EXE packages specifically, confirm that it accepts MSIX. An MSIX package installs without prompts when your management system deploys it and takes no vendor-specific switches.
* **Git for Windows.** Code sessions that use a Git worktree need Git for Windows, and so do [hooks written for Bash](/docs/third-party/claude-desktop/hooks#hooks-on-windows-devices-without-git-for-windows). Claude Desktop versions earlier than 2.9939.2 need it for every Code session. On those versions, either install Git on the devices whose users will work in Code, or turn **Code in Claude Desktop** off under [Product availability](/docs/government/config/settings#product-availability) so that users are not prompted to install Git.
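
For a manual test on one device, the trusted app check and the machine-wide install can be combined. This is a minimal sketch, assuming that your baseline sets **Allow all trusted apps to install** through Group Policy (which writes the registry value read here), that the package needs no separate license file, and that you run it elevated. The function names are hypothetical.

```python
import subprocess
import sys

# Assumption: the policy is delivered through Group Policy at this location.
POLICY_KEY = r"SOFTWARE\Policies\Microsoft\Windows\Appx"


def read_trusted_apps_policy():
    """Return the AllowAllTrustedApps value, or None if it is not configured."""
    import winreg  # available only on Windows

    try:
        with winreg.OpenKey(winreg.HKEY_LOCAL_MACHINE, POLICY_KEY) as key:
            value, _ = winreg.QueryValueEx(key, "AllowAllTrustedApps")
            return value
    except FileNotFoundError:
        return None


def policy_blocks_install(value) -> bool:
    """Treat only an explicitly disabled policy (0) as blocking."""
    return value == 0


def provision_command(msix_path: str) -> list:
    """Build the PowerShell call that provisions the package for all users."""
    # PowerShell escapes a single quote inside a single-quoted string by doubling it.
    quoted = "'" + msix_path.replace("'", "''") + "'"
    # Assumption: no license file ships with the package, hence -SkipLicense.
    script = (
        f"Add-AppxProvisionedPackage -Online -PackagePath {quoted} "
        "-SkipLicense -ErrorAction Stop"
    )
    return ["powershell.exe", "-NoProfile", "-NonInteractive", "-Command", script]


if __name__ == "__main__" and sys.platform == "win32":
    if policy_blocks_install(read_trusted_apps_policy()):
        sys.exit("Allow all trusted apps to install is disabled by policy.")
    # The first argument is the path to the downloaded .msix file.
    subprocess.run(provision_command(sys.argv[1]), check=True)
```

For the fleet rollout itself, use your management system or the published Intune scripts.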

## Application control rules

If you enforce application control with AppLocker or App Control for Business (formerly Windows Defender Application Control), allow Claude Desktop by publisher or by package family name rather than by path, and let the rule match any version, so that it keeps matching as the app updates.

| Identifier | Value |
| - | - |
| Package name | `Claude` |
| Package family name | `Claude_pzs8sxrjxfjjc` |
| Publisher display name | Anthropic, PBC |

These values identify the `.msix` package from the download site and the offline installer, and they do not change between versions or architectures.
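
An AppLocker packaged app rule matches on the package's publisher subject, which is not the same string as the display name in the table. This sketch reads the subject from a reference device's `Get-AppxPackage` output, confirms the package family name, and builds a rule that matches any version. The file name, the rule name, and the choice of Everyone (`S-1-1-0`) as the target are assumptions to adjust for your policy.

```python
import json
import sys
import uuid
import xml.etree.ElementTree as ET

# On a device with Claude Desktop installed (claude-package.json is a hypothetical name):
#   Get-AppxPackage -Name Claude |
#     Select-Object Name, Publisher, PackageFamilyName |
#     ConvertTo-Json | Set-Content -Encoding UTF8 claude-package.json
FAMILY_NAME = "Claude_pzs8sxrjxfjjc"


def build_rule(package_json: str) -> ET.Element:
    """Return a FilePublisherRule element for the Appx rule collection."""
    records = json.loads(package_json)
    if isinstance(records, dict):  # ConvertTo-Json emits an object for a single result
        records = [records]
    package = next((r for r in records if r["PackageFamilyName"] == FAMILY_NAME), None)
    if package is None:
        raise ValueError(f"{FAMILY_NAME} not found in the export")

    rule = ET.Element("FilePublisherRule", {
        "Id": str(uuid.uuid4()),
        "Name": "Allow Claude Desktop",  # assumption: any descriptive name
        "Description": "",
        "UserOrGroupSid": "S-1-1-0",     # assumption: applies to Everyone
        "Action": "Allow",
    })
    conditions = ET.SubElement(rule, "Conditions")
    condition = ET.SubElement(conditions, "FilePublisherCondition", {
        "PublisherName": package["Publisher"],
        "ProductName": package["Name"],
        "BinaryName": "*",
    })
    # An open-ended range keeps the rule matching as the app updates.
    ET.SubElement(condition, "BinaryVersionRange",
                  {"LowSection": "0.0.0.0", "HighSection": "*"})
    return rule


if __name__ == "__main__" and len(sys.argv) > 1:
    # utf-8-sig drops the byte order mark that Windows PowerShell writes.
    with open(sys.argv[1], encoding="utf-8-sig") as export:
        print(ET.tostring(build_rule(export.read()), encoding="unicode"))
```

Add the printed element to the `Appx` rule collection of your existing policy, and try it in audit mode before you enforce it.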

Claude Desktop runs Chat conversations, Cowork tasks, and Code sessions through an agent helper named `claude.exe`, a separate executable signed by Anthropic. With the standard installer, the app downloads the helper and places it under each user's profile rather than inside the package. The helper runs during conversations, tasks, and Code sessions and connects to your Claude for Government host. If AppLocker executable rules, App Control for Business, or endpoint security software with path-based rules apply on your devices, allow the helper by publisher too, as described under [Endpoint security software](/docs/third-party/claude-desktop/installation-troubleshooting#endpoint-security-software).
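
To find the signer to name in that publisher rule, you can collect signatures from a pilot device. This sketch groups every `claude.exe` found under the user profiles by certificate subject and sets aside files without a valid signature. Searching all of `C:\Users` and the `helpers.csv` file name are assumptions.

```python
import csv
import io
import sys
from collections import defaultdict

# From an elevated PowerShell session (helpers.csv is a hypothetical name):
#   Get-ChildItem C:\Users -Recurse -Force -Filter claude.exe -ErrorAction SilentlyContinue |
#     Get-AuthenticodeSignature |
#     Select-Object Path, Status, @{n='Subject';e={$_.SignerCertificate.Subject}} |
#     Export-Csv -NoTypeInformation -Encoding UTF8 helpers.csv


def group_by_signer(csv_text: str):
    """Return ({subject: [paths]}, [paths without a valid signature])."""
    signers = defaultdict(list)
    not_valid = []
    for row in csv.DictReader(io.StringIO(csv_text)):
        if row["Status"] == "Valid":
            signers[row["Subject"]].append(row["Path"])
        else:
            not_valid.append(row["Path"])
    return dict(signers), not_valid


if __name__ == "__main__" and len(sys.argv) > 1:
    # utf-8-sig drops the byte order mark that Windows PowerShell writes.
    with open(sys.argv[1], encoding="utf-8-sig", newline="") as export:
        signers, not_valid = group_by_signer(export.read())
    for subject, paths in signers.items():
        print(f"{subject}: {len(paths)} file(s)")
    for path in not_valid:
        print(f"No valid signature: {path}")
```

The paths differ from one user profile to the next while the signer stays the same, which is why a publisher rule holds up where a path rule does not. Unrelated files can share the name `claude.exe`, so confirm that the subject names Anthropic before you build a rule from it.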

## Cowork virtualization

Cowork runs the shell commands that Claude issues inside a dedicated virtual machine that the app manages on each device, and Advanced file analysis in Chat uses the same virtual machine. Users install nothing for this, but each device must be able to start the virtual machine. The [Cowork readiness check](/docs/third-party/claude-desktop/installation#check-device-readiness) verifies most of these requirements on a device without installing anything or signing in. Run it as an administrator so that it can read the service logon right.

* **Virtual Machine Platform.** Enable the **Virtual Machine Platform** optional Windows feature (`VirtualMachinePlatform`) on every device before rollout, for example by running `Enable-WindowsOptionalFeature -Online -FeatureName VirtualMachinePlatform -All -NoRestart` from an elevated PowerShell session, then restart the device so that the feature takes effect. Without the feature, users who have Cowork or Advanced file analysis in Chat see an **Additional setup needed** card. Its **Enable** button asks Windows to run PowerShell as an administrator, which a standard user cannot approve.
* **Hardware virtualization.** Turn on hardware virtualization in each device's firmware (Intel VT-x or AMD-V on x64 devices).
* **Service logon right.** If your security baseline manages the **Log on as a service** right through Group Policy or MDM, include the built-in `NT VIRTUAL MACHINE\Virtual Machines` group (SID `S-1-5-83-0`), and keep it out of **Deny log on as a service**. To check a device and change the policy, follow [Windows security policy blocks the Cowork workspace](/docs/third-party/claude-desktop/installation-troubleshooting#windows-security-policy-blocks-the-workspace) in the Claude Desktop documentation.
* **Uncompressed application data.** Exclude `%LOCALAPPDATA%\Claude-3p` from NTFS compression and Encrypting File System (EFS) policies, because either one can keep the virtual machine from starting.
* **Virtual desktops.** On virtual desktop infrastructure, the Windows desktops themselves run as virtual machines, so the app's virtual machine can start only where the hosting platform exposes nested virtualization to them. Run the readiness check on one desktop in each pool, and make Cowork and Advanced file analysis in Chat available to virtual desktop users only where the check passes. On desktops that reset when users sign out, also [keep each user's Windows profile](/docs/third-party/claude-desktop/data-storage#virtual-desktops).
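
The service logon right and the application data attributes can also be inspected directly when you troubleshoot a device. This is a minimal sketch, not a replacement for the readiness check. It assumes an elevated session under the affected user's account, so that `secedit` can export user rights and `%LOCALAPPDATA%` points at the right profile. The function names are hypothetical.

```python
import os
import stat
import subprocess
import sys
import tempfile
from pathlib import Path

# The export can list the group by SID or by name.
VM_GROUP = {"S-1-5-83-0", r"NT VIRTUAL MACHINE\Virtual Machines"}
BLOCKING_ATTRIBUTES = stat.FILE_ATTRIBUTE_COMPRESSED | stat.FILE_ATTRIBUTE_ENCRYPTED


def parse_user_rights(inf_text: str) -> dict:
    """Map each Se* right in a secedit export to its set of accounts."""
    rights = {}
    for line in inf_text.splitlines():
        name, separator, value = line.partition("=")
        if separator and name.strip().startswith("Se"):
            # secedit prefixes SIDs with an asterisk.
            rights[name.strip()] = {e.strip().lstrip("*") for e in value.split(",")}
    return rights


def service_logon_ok(rights: dict) -> bool:
    """True if the group is listed in the allow right and not in the deny right."""
    allowed = rights.get("SeServiceLogonRight", set()) & VM_GROUP
    denied = rights.get("SeDenyServiceLogonRight", set()) & VM_GROUP
    return bool(allowed) and not denied


def compressed_or_encrypted(attributes: int) -> bool:
    """True if the NTFS compression or EFS attribute bit is set."""
    return bool(attributes & BLOCKING_ATTRIBUTES)


if __name__ == "__main__" and sys.platform == "win32":
    with tempfile.TemporaryDirectory() as folder:
        export = Path(folder) / "rights.inf"
        subprocess.run(["secedit", "/export", "/cfg", str(export),
                        "/areas", "USER_RIGHTS", "/quiet"], check=True)
        rights = parse_user_rights(export.read_text(encoding="utf-16"))
    print("Service logon right OK:", service_logon_ok(rights))

    data = Path(os.environ["LOCALAPPDATA"]) / "Claude-3p"
    if data.exists():
        for path in [data, *data.rglob("*")]:
            if compressed_or_encrypted(path.stat().st_file_attributes):
                print("Compressed or encrypted:", path)
```

The logon check looks only for the group's own entry, so it does not detect a deny that applies through a broader group.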

### If some devices are not ready for Cowork

You can deploy Claude Desktop to devices that do not yet meet the [Cowork virtualization](#cowork-virtualization) requirements. First, have a tenant administrator or organization owner set **Claude Desktop home** to **Chat only** under [Product availability](/docs/government/config/settings#product-availability) for the users of those devices, for example through a [directory group](/docs/government/config/overview#group-specific-settings). With **Chat only** in effect on a [current version](/docs/government/deploy-desktop/configure#before-you-begin) of the app, those users keep Chat (without Advanced file analysis) and Code sessions are unaffected. The app does not download or start the virtual machine, and it does not show the **Additional setup needed** card. Reset **Claude Desktop home** once those devices meet the requirements.

* **The setting follows the user.** **Chat only** applies on every computer the user signs in on, so they also lose Cowork on computers that are ready for it.
* **Office files need the virtual machine.** Without it, Claude cannot read Word, Excel, or PowerPoint files that users attach in Chat. Chat cannot preview those files either, so users open them in their own apps.
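
Because **Chat only** is set per user while readiness is per device, it helps to see who is affected before you fill the directory group. This sketch assumes that you have a list of the devices each user signs in on and a set of devices that passed the readiness check. The user and device names are hypothetical.

```python
def plan_chat_only(devices_by_user: dict, ready_devices: set):
    """Return (users for the Chat only group, {user: ready devices that lose Cowork})."""
    chat_only = set()
    lost_cowork = {}
    for user, devices in devices_by_user.items():
        if devices - ready_devices:  # at least one device is not ready
            chat_only.add(user)
            # The setting follows the user, so their ready devices lose Cowork too.
            if devices & ready_devices:
                lost_cowork[user] = devices & ready_devices
    return chat_only, lost_cowork


# Hypothetical sign-in data and readiness results.
users = {
    "ana": {"laptop-1"},
    "ben": {"laptop-2", "vdi-pool-a"},
    "cai": {"vdi-pool-a"},
}
group, lost = plan_chat_only(users, {"laptop-1", "laptop-2"})
print(sorted(group))  # ['ben', 'cai']
print(lost)           # {'ben': {'laptop-2'}}
```

Users in the second result are the ones whose remaining devices you may want to fix first.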

## Configuration, network, and accounts

Confirm the remaining prerequisites on [Connect Claude Desktop to Claude for Government](/docs/government/deploy-desktop/configure): the registry values under [Windows](/docs/government/deploy-desktop/configure#windows), the hosts under [Network access](/docs/government/deploy-desktop/configure#network-access), and the user accounts under [Before you begin](/docs/government/deploy-desktop/configure#before-you-begin).
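
As a quick first pass on network access, you can test whether a device reaches each listed host. This is a minimal sketch that assumes the hosts accept connections on port 443. It opens a direct TCP connection, so it does not reflect traffic that goes through a proxy or TLS inspection.

```python
import socket
import sys


def can_connect(host: str, port: int = 443, timeout: float = 5.0) -> bool:
    """True if a direct TCP connection opens within the timeout (port 443 is an assumption)."""
    try:
        with socket.create_connection((host, port), timeout=timeout):
            return True
    except OSError:  # covers DNS failures, refused connections, and timeouts
        return False


if __name__ == "__main__":
    # Pass the hosts from the Network access list as arguments.
    for host in sys.argv[1:]:
        print(host, "reachable" if can_connect(host) else "unreachable")
```

For example, run `python check_hosts.py downloads.claude.ai` (the script name is hypothetical) and add the other hosts from the list.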